---
title: SDKs, CLI, and libraries
url: https://platform.claude.com/docs/en/cli-sdks-libraries/overview
description: "Official tools for building with the Claude API: client SDKs, the ant CLI, the Terraform provider, and framework-specific libraries."
---

Anthropic provides four kinds of official tooling for building with the Claude API:

* **CLI:** The `ant` command-line tool for shell scripting and interactive use.
* **Client SDKs:** General-purpose Messages API clients for Python, TypeScript, C#, Go, Java, PHP, Ruby, and Rust (in beta). They also cover [Claude Managed Agents](https://platform.claude.com/docs/en/managed-agents/overview) and most of the [Admin API](https://platform.claude.com/docs/en/manage-claude/admin-api). Each SDK provides idiomatic interfaces, type safety, and built-in support for streaming, retries, error handling, and [OpenTelemetry tracing](https://platform.claude.com/docs/en/manage-claude/opentelemetry/sdk).
* **Terraform provider:** The `anthropics/anthropic` [Terraform provider](https://platform.claude.com/docs/en/cli-sdks-libraries/sdks/terraform) for managing Claude Platform resources, such as workspaces and agents, as code.
* **Libraries and integrations:** Packages and compatibility layers that expose Claude through another framework’s API surface instead of through the Messages API directly.
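
As a rough illustration of the streaming, retry, and error-handling support in the client SDKs, here is a minimal Python sketch. It assumes the `anthropic` package exposes `messages.create`, `messages.stream`, the `max_retries` option, and the exception classes shown, so check them against the version you install. The helper names and the `CLAUDE_MODEL` environment variable are hypothetical.

```python
import os
from typing import Any, Iterator


def ask(client: Any, model: str, prompt: str) -> str:
    """Hypothetical helper: send one request and join the text blocks."""
    message = client.messages.create(
        model=model,
        max_tokens=1024,
        messages=[{"role": "user", "content": prompt}],
    )
    return "".join(block.text for block in message.content if block.type == "text")


def ask_streaming(client: Any, model: str, prompt: str) -> Iterator[str]:
    """Hypothetical helper: yield text chunks as they arrive."""
    with client.messages.stream(
        model=model,
        max_tokens=1024,
        messages=[{"role": "user", "content": prompt}],
    ) as stream:
        yield from stream.text_stream


def main() -> None:
    import anthropic  # Imported here so the helpers load without the SDK.

    # Assumption: the client reads ANTHROPIC_API_KEY from the environment.
    client = anthropic.Anthropic(max_retries=3)
    model = os.environ["CLAUDE_MODEL"]  # Hypothetical variable holding a model ID.
    try:
        print(ask(client, model, "Say hello."))
        for chunk in ask_streaming(client, model, "Count to five."):
            print(chunk, end="", flush=True)
    except anthropic.APIConnectionError:
        print("Could not reach the API.")
    except anthropic.APIStatusError as err:
        # Raised when the API returns an error status that retries did not resolve.
        print(f"Request failed with status {err.status_code}.")


# Only call the API when a model has been configured.
if __name__ == "__main__" and "CLAUDE_MODEL" in os.environ:
    main()
```

Passing the client in as an argument keeps retry settings in one place and lets you substitute a stub in tests.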

<Info>
  For the full API specification, see the [API reference](https://platform.claude.com/docs/en/api/overview).
</Info>

## CLI and Terraform

<CardGroup cols={3}>
  <Card title="ant CLI" href="https://platform.claude.com/docs/en/cli-sdks-libraries/cli/quickstart">
    Shell scripting, typed flags, response transforms
  </Card>

  <Card title="Terraform" href="https://platform.claude.com/docs/en/cli-sdks-libraries/sdks/terraform">
    Declarative management of Claude Platform resources
  </Card>
</CardGroup>

## Client SDKs

<CardGroup cols={3}>
  <Card title="Python" href="https://platform.claude.com/docs/en/cli-sdks-libraries/sdks/python">
    Sync and async clients, Pydantic models
  </Card>

  <Card title="TypeScript" href="https://platform.claude.com/docs/en/cli-sdks-libraries/sdks/typescript">
    Node.js, Deno, Bun, and browser support
  </Card>

  <Card title="C#" href="https://platform.claude.com/docs/en/cli-sdks-libraries/sdks/csharp">
    .NET Standard 2.0+, IChatClient integration
  </Card>

  <Card title="Go" href="https://platform.claude.com/docs/en/cli-sdks-libraries/sdks/go">
    Context-based cancellation, functional options
  </Card>

  <Card title="Java" href="https://platform.claude.com/docs/en/cli-sdks-libraries/sdks/java">
    Builder pattern, CompletableFuture async
  </Card>

  <Card title="PHP" href="https://platform.claude.com/docs/en/cli-sdks-libraries/sdks/php">
    Value objects, builder pattern
  </Card>

  <Card title="Ruby" href="https://platform.claude.com/docs/en/cli-sdks-libraries/sdks/ruby">
    Sorbet types, streaming helpers
  </Card>

  <Card title="Rust (beta)" href="https://platform.claude.com/docs/en/cli-sdks-libraries/sdks/rust">
    Async client, typed requests and errors
  </Card>
</CardGroup>

Each major version of a client SDK sends one [API version](https://platform.claude.com/docs/en/api/versioning) by default. To move to a new API version, upgrade to the SDK major version that sends it. For API version `2026-10-21`, see [Switch to 2026-10-21](https://platform.claude.com/docs/en/api/migration-2026-10-21#upgrade).
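
Because the default API version is tied to the SDK major version, one way to avoid switching by accident is to pin the dependency below the next major version and flag upgrades that cross it. The sketch below assumes plain `MAJOR.MINOR.PATCH` version strings. The function names and the `2.24.0` and `3.0.0` Python SDK versions are hypothetical.

```python
def major(version: str) -> int:
    """Return the major component. Assumes a MAJOR.MINOR.PATCH string."""
    return int(version.split(".", 1)[0])


def crosses_major(installed: str, target: str) -> bool:
    """Hypothetical check: True if the upgrade may change the default API version."""
    return major(installed) != major(target)


def pin_to_major(package: str, version: str) -> str:
    """Build a pip requirement that excludes the next major version."""
    return f"{package}>={version},<{major(version) + 1}"


print(crosses_major("2.24.0", "2.25.0"))    # False
print(crosses_major("2.25.0", "3.0.0"))     # True (3.0.0 is hypothetical)
print(pin_to_major("anthropic", "2.25.0"))  # anthropic>=2.25.0,<3
```

To check the version in your environment, you can pass `importlib.metadata.version("anthropic")` as `installed`.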

## Latest versions

| Tool | Latest version | Package |
| ----- | ----- | ----- |
| ant CLI | `2.24.0` | [`github.com/anthropics/anthropic-cli`](https://github.com/anthropics/anthropic-cli/releases) |
| Python | `2.25.0` | [`anthropic` on PyPI](https://pypi.org/project/anthropic/) |
| TypeScript | `1.25.0` | [`@anthropic-ai/sdk`](https://www.npmjs.com/package/@anthropic-ai/sdk) |
| C# | `13.25.0` | [`Anthropic`](https://www.nuget.org/packages/Anthropic) |
| Go | `2.27.0` | [`github.com/anthropics/anthropic-sdk-go/v2`](https://pkg.go.dev/github.com/anthropics/anthropic-sdk-go/v2) |
| Java | `3.27.0` | [`com.anthropic:anthropic-java`](https://central.sonatype.com/artifact/com.anthropic/anthropic-java) |
| PHP | `1.25.0` | [`anthropic-ai/sdk`](https://packagist.org/packages/anthropic-ai/sdk) |
| Ruby | `2.25.0` | [`anthropic` on RubyGems](https://rubygems.org/gems/anthropic) |
| Rust | `0.5.0` | [`anthropic` on crates.io](https://crates.io/crates/anthropic) |

The same versions are available as JSON at `https://platform.claude.com/docs/sdk-versions.json`.
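
If you want to read these versions from a script, a minimal sketch using only the standard library could look like this. It assumes the URL is reachable without authentication and makes no assumption about the JSON structure. The function name is hypothetical.

```python
import json
from typing import Any
from urllib.request import urlopen

SDK_VERSIONS_URL = "https://platform.claude.com/docs/sdk-versions.json"


def fetch_sdk_versions(url: str = SDK_VERSIONS_URL, timeout: float = 10.0) -> Any:
    """Hypothetical helper: download and parse the versions document.

    Assumption: the URL needs no authentication. The parsed JSON is
    returned unchanged because its structure is not assumed here.
    """
    with urlopen(url, timeout=timeout) as response:
        return json.load(response)
```

Calling `print(json.dumps(fetch_sdk_versions(), indent=2))` shows the structure so you can decide which fields to rely on.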

## Libraries and integrations

Libraries and integrations expose Claude through another framework’s API surface. They are not general-purpose Messages API clients.

<CardGroup cols={3}>
  <Card title="Apple Foundation Models" href="https://platform.claude.com/docs/en/cli-sdks-libraries/libraries/apple-foundation-models">
    Swift package for Apple’s `LanguageModelSession` API
  </Card>

  <Card title="OpenAI SDK compatibility" href="https://platform.claude.com/docs/en/cli-sdks-libraries/libraries/openai-sdk">
    Use Claude through the OpenAI SDK surface
  </Card>
</CardGroup>
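
To show what exposing Claude through another API surface can look like, here is a minimal sketch with the OpenAI Python SDK. The base URL is an assumption to confirm against the compatibility page, and the helper name and the `CLAUDE_MODEL` environment variable are hypothetical.

```python
import os
from typing import Any


def ask_via_openai_sdk(client: Any, model: str, prompt: str) -> str:
    """Hypothetical helper: uses the Chat Completions shape, not the Messages API shape."""
    completion = client.chat.completions.create(
        model=model,
        messages=[{"role": "user", "content": prompt}],
    )
    # The content field can be None, so fall back to an empty string.
    return completion.choices[0].message.content or ""


def main() -> None:
    from openai import OpenAI  # Imported here so the helper loads without the SDK.

    client = OpenAI(
        api_key=os.environ["ANTHROPIC_API_KEY"],   # A Claude API key, not an OpenAI key.
        base_url="https://api.anthropic.com/v1/",  # Assumption: compatibility endpoint.
    )
    model = os.environ["CLAUDE_MODEL"]  # Hypothetical variable holding a model ID.
    print(ask_via_openai_sdk(client, model, "Say hello."))


# Only call the API when a model has been configured.
if __name__ == "__main__" and "CLAUDE_MODEL" in os.environ:
    main()
```

In this sketch only the key, base URL, and model ID are specific to Claude; the request and response keep the OpenAI SDK’s shape.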

## Building agents or using Claude Code?

The CLI, client SDKs, and libraries are for calling the Claude API yourself: you send each request and handle each response. Claude Code, the Claude Agent SDK, and Claude Managed Agents work at a higher level and provide the agent loop, tool execution, and runtime for you.
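
To make that difference concrete, the sketch below shows roughly the loop you would write yourself on top of a client SDK. It assumes the Messages API tool-use shape (`stop_reason`, `tool_use` blocks, and `tool_result` blocks) as exposed by the Python SDK. The function name, `handlers`, and `max_turns` are hypothetical, and this is not how the higher-level tools are implemented.

```python
from typing import Any, Callable


def run_agent_loop(
    client: Any,
    model: str,
    prompt: str,
    tools: list[dict[str, Any]],
    handlers: dict[str, Callable[..., str]],  # Hypothetical: tool name -> function.
    max_turns: int = 10,  # Hypothetical cap so the loop always terminates.
) -> str:
    messages: list[dict[str, Any]] = [{"role": "user", "content": prompt}]
    for _ in range(max_turns):
        response = client.messages.create(
            model=model, max_tokens=1024, tools=tools, messages=messages
        )
        # Assumption: any stop reason other than "tool_use" ends the loop.
        if response.stop_reason != "tool_use":
            return "".join(b.text for b in response.content if b.type == "text")

        # Keep the assistant turn so each result can be matched to its call.
        messages.append({"role": "assistant", "content": response.content})

        # Run every requested tool and send the results back as a user turn.
        results = [
            {
                "type": "tool_result",
                "tool_use_id": block.id,
                "content": handlers[block.name](**block.input),
            }
            for block in response.content
            if block.type == "tool_use"
        ]
        messages.append({"role": "user", "content": results})

    raise RuntimeError(f"No final answer after {max_turns} turns")
```

The sketch leaves out handling for tool failures and unknown tool names, which a real loop would need.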

<CardGroup cols={3}>
  <Card title="Claude Code" href="https://code.claude.com/docs/en/overview">
    Agentic coding tool for delegating coding tasks to Claude
  </Card>

  <Card title="Claude Agent SDK" href="https://code.claude.com/docs/en/agent-sdk/overview">
    Build agents that run in a process you operate
  </Card>

  <Card title="Claude Managed Agents" href="https://platform.claude.com/docs/en/managed-agents/overview">
    Run agents in Anthropic’s managed infrastructure
  </Card>
</CardGroup>
