---
title: SDK middleware
url: https://platform.claude.com/docs/en/cli-sdks-libraries/middleware
description: Intercept and modify the SDK's requests and responses.
featureMetadata:
  supportedModels:
    - claude-fable-5-2
    - claude-mythos-5-2
    - claude-fable-5-1
    - claude-mythos-5-1
    - claude-fable-5
    - claude-mythos-5
    - claude-mythos-preview
    - claude-opus-5-6
    - claude-opus-5-5
    - claude-opus-5
    - claude-sonnet-5-6
    - claude-sonnet-5-5
    - claude-sonnet-5
    - claude-haiku-5-5
    - claude-haiku-4-5-20251001
    - claude-opus-4-8
    - claude-opus-4-7
    - claude-opus-4-6
    - claude-sonnet-4-6
    - claude-opus-4-5-20251101
  supportedPlatforms:
    Claude API: stable
    Amazon Bedrock: stable
    Amazon Bedrock (bedrock-runtime): stable
    Claude Platform on AWS: stable
    Claude Models on Google Cloud (Anthropic managed): stable
    Claude Models on Google Cloud (Google managed): stable
    Microsoft Foundry: stable
---

The Anthropic SDK provides a middleware (or interceptor) hook. The hook runs your code before the HTTP client sends a request and after the HTTP client receives the response. Use middleware for cross-cutting concerns such as logging, custom retries, request annotation, and a [fallback model](https://platform.claude.com/docs/en/cli-sdks-libraries/middleware#built-in-middleware) for declined requests.

```mermaid
sequenceDiagram
    accTitle: How a request and its response pass through middleware
    accDescr: Your code calls the SDK. On each attempt, including each automatic retry, the SDK passes the request to Middleware A. Middleware A forwards the request to Middleware B. Middleware B forwards the request to the HTTP client. The response returns from the HTTP client through Middleware B and then Middleware A to the SDK. After the last attempt, the SDK returns the result to your code.
    autonumber
    participant App as Your code
    participant SDK as SDK
    participant M1 as Middleware A
    participant M2 as Middleware B
    participant HTTP as HTTP client
    App->>SDK: API call
    loop Each attempt, including retries
        SDK->>M1: request
        M1->>M2: request
        M2->>HTTP: request
        HTTP-->>M2: response
        M2-->>M1: response
        M1-->>SDK: response
    end
    SDK-->>App: result
```

Each middleware can inspect or replace the request on the way out and the response on the way back.
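
The following minimal sketch shows one middleware that replaces both the request and the response. It doesn’t use the SDK: `Request`, `Response`, `annotate`, `send`, and the `x-trace-id` header are hypothetical stand-ins, and the SDK’s own types can expose different ways to build a modified copy.

```python
from dataclasses import dataclass, field, replace
from typing import Callable


# Hypothetical stand-ins, not the SDK's request and response types.
@dataclass(frozen=True)
class Request:
    url: str
    headers: dict[str, str] = field(default_factory=dict)


@dataclass(frozen=True)
class Response:
    status_code: int
    body: str


def annotate(request: Request, call_next: Callable[[Request], Response]) -> Response:
    # On the way out: forward a copy that has one extra (hypothetical) header.
    tagged = replace(request, headers={**request.headers, "x-trace-id": "abc"})
    response = call_next(tagged)
    # On the way back: return a replacement response with an uppercased body.
    return replace(response, body=response.body.upper())


def send(request: Request) -> Response:
    # Hypothetical HTTP client that echoes the header it received.
    return Response(200, f"trace={request.headers.get('x-trace-id')}")


original = Request(url="https://example.invalid/messages")
result = annotate(original, send)
print(result.body)  # TRACE=ABC
print(original.headers)  # {}
```

Because the sketch forwards a copy, the original request stays unchanged.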

Middleware runs on each attempt to send a request, so each of the SDK’s automatic retries passes through every middleware again. As a result, middleware that logs or times a request does so once for each attempt.
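
As a rough model, the retry loop sits outside the middleware, so one call from your code can run the middleware several times. This sketch doesn’t use the SDK. The function names and the scripted status codes are for illustration. Like the SDK, the sketch retries up to two times by default on the statuses 408, 409, 429, and 500 and above. It leaves out the SDK’s handling of connection errors, timeouts, the `x-should-retry` header, and the wait between attempts.

```python
from typing import Callable

seen: list[int] = []


def recording_middleware(request: str, call_next: Callable[[str], int]) -> int:
    # Records one status code each time the middleware runs.
    status = call_next(request)
    seen.append(status)
    return status


# Hypothetical HTTP client: fails twice, then succeeds.
statuses = iter([500, 500, 200])


def send(request: str) -> int:
    return next(statuses)


def call_with_retries(request: str, max_retries: int = 2) -> int:
    # Retry while the status is 408, 409, 429, or 500 and above.
    for _ in range(max_retries + 1):
        status = recording_middleware(request, send)
        if status < 500 and status not in (408, 409, 429):
            break
    return status


final = call_with_retries("example request")
print(final, seen)  # 200 [500, 500, 200]
```

The caller receives one result, but the middleware records three attempts.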

## Registering middleware

You can write each middleware as a function whose parameters include the outgoing request and the next handler. The next handler is the next middleware in the list. For the last middleware, the next handler sends the request with the HTTP client.

Call `call_next(request)` (typescript: `next(request)`; csharp: `next(request, cancellationToken)`; go: `next(req)`; java: `nextClient.execute(request, requestOptions)`; php: `$next($request)`; ruby: `call_next.call(request)`; rust: `next.run(request)`) to forward the request to the next handler. Return that call’s response or a replacement for it. Anything before that call runs on the way out; anything after that call runs on the way back.

<CodeGroup exclude="shell">
  <CodeGroupItem language="cURL">
    Middleware is a feature of the [Anthropic SDK](https://platform.claude.com/docs/en/cli-sdks-libraries/overview). Raw HTTP requests have no equivalent.
  </CodeGroupItem>

  <CodeGroupItem language="CLI">
    Middleware is a feature of the [Anthropic SDK](https://platform.claude.com/docs/en/cli-sdks-libraries/overview). The CLI has no equivalent.
  </CodeGroupItem>

  ```python Python
  from typing import Any

  from anthropic import Anthropic, APIRequest, APIResponse, CallNext


  def logging_middleware(request: APIRequest, call_next: CallNext) -> APIResponse[Any]:
      # Before the request
      print(f"-> {request.method} {request.url}")

      # Forward the request to the next handler
      response = call_next(request)

      # After the request
      print(f"<- {response.status_code}")

      return response


  # AsyncAnthropic accepts only async middleware. Declare the function with async def,
  # await call_next(request), and use the AsyncCallNext and AsyncAPIResponse types.
  client = Anthropic(middleware=[logging_middleware])
  ```

  ```typescript TypeScript
  import Anthropic from "@anthropic-ai/sdk";
  import type { Middleware } from "@anthropic-ai/sdk";

  const loggingMiddleware: Middleware = async (request, next) => {
    // Before the request
    console.log("->", request.method, request.url);

    // Forward the request to the next handler
    const response = await next(request);

    // After the request
    console.log("<-", response.status);

    return response;
  };

  const client = new Anthropic({ middleware: [loggingMiddleware] });
  ```

  ```csharp C#
  using System;
  using Anthropic;
  using Anthropic.Core;

  AnthropicClient client = new()
  {
      Handlers =
      [
          Handler.Create(async (request, next, cancellationToken) =>
          {
              // Before the request
              Console.WriteLine($"Sending {request.Method} {request.RequestUri}");

              // Forward the request to the next handler
              var response = await next(request, cancellationToken);

              // After the request
              Console.WriteLine($"Received {(int)response.StatusCode}");

              return response;
          }),
      ],
  };
  ```

  ```go Go
  package main

  import (
  	"log/slog"
  	"net/http"
  	"time"

  	"github.com/anthropics/anthropic-sdk-go/v2"
  	"github.com/anthropics/anthropic-sdk-go/v2/option"
  )

  func main() {
  	client := anthropic.NewClient(
  		// option.WithProfile(), option.WithConfig(), and option.WithFederationTokenProvider()
  		// can send a request again with a new token after a 401 response. As an exception,
  		// middleware registered before such an option doesn't run on that attempt.
  		option.WithMiddleware(func(req *http.Request, next option.MiddlewareNext) (*http.Response, error) {
  			// Before the request
  			start := time.Now()
  			slog.Info("sending request", "method", req.Method, "url", req.URL)

  			// Forward the request to the next handler
  			res, err := next(req)
  			if err != nil {
  				return nil, err
  			}

  			// After the request
  			slog.Info("received response", "status", res.StatusCode, "duration", time.Since(start))

  			return res, nil
  		}),
  	)
  	_ = client // Use the client to make requests.
  }
  ```

  ```java Java
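  import com.anthropic.client.AnthropicClient;
  import com.anthropic.client.okhttp.AnthropicOkHttpClient;
  import com.anthropic.core.http.HttpResponse;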
  import com.anthropic.core.http.Interceptor;

  void main() {
      AnthropicClient client = AnthropicOkHttpClient.builder()
          .fromEnv()
          // A syncOnly() interceptor makes asynchronous calls, such as calls through
          // client.async(), fail. An asyncOnly() interceptor makes synchronous calls fail.
          // In asyncOnly(), call nextClient.executeAsync(request, requestOptions).
          .addInterceptor(Interceptor.syncOnly((nextClient, request, requestOptions) -> {
              // Before the request
              IO.println(request.method() + " /" + String.join("/", request.pathSegments()));

              // Forward the request to the next handler
              HttpResponse response = nextClient.execute(request, requestOptions);

              // After the request
              IO.println(response.statusCode());

              return response;
          }))
          .build();
  }
  ```

  <CodeGroupItem>
    ```php PHP
    <?php

    use Anthropic\Client;
    use Psr\Http\Message\RequestInterface;
    use Psr\Http\Message\ResponseInterface;

    $loggingMiddleware = function (RequestInterface $request, callable $next): ResponseInterface {
        // Before the request
        error_log("-> {$request->getMethod()} {$request->getUri()}");

        // Forward the request to the next handler
        $response = $next($request);

        // After the request
        error_log("<- {$response->getStatusCode()}");

        return $response;
    };

    $client = new Client(requestOptions: ['middleware' => [$loggingMiddleware]]);
    ```

    For middleware classes, the request options argument, and how middleware interacts with retries, errors, and request signing, see [Middleware in the PHP SDK](https://platform.claude.com/docs/en/cli-sdks-libraries/sdks/php#middleware).
  </CodeGroupItem>

  ```ruby Ruby
  require "anthropic"

  logging_middleware = lambda do |request, call_next|
    # Before the request
    puts "-> #{request.method.upcase} #{request.url}"

    # Forward the request to the next handler
    response = call_next.call(request)

    # After the request
    puts "<- #{response.status}"

    response
  end

  client = Anthropic::Client.new(middleware: [logging_middleware])
  ```

  ```rust Rust
  use anthropic::{ClientBuilder, middleware};

  #[tokio::main]
  async fn main() -> anthropic::Result<()> {
      let logging = middleware::from_fn(async |request, next| {
          // Before the request
          println!("-> {} {}", request.method(), request.uri());

          // Forward the request to the next handler
          let response = next.run(request).await?;

          // After the request
          println!("<- {}", response.status());

          Ok(response)
      });

      let client = ClientBuilder::from_env().middleware(logging).build()?;
      Ok(())
  }
  ```
</CodeGroup>

To register more than one middleware, pass all of them when you create the client. For example, use `middleware=[first, second]` (typescript, ruby: `middleware: [first, second]`; csharp: `Handlers = [first, second]`; go: `option.WithMiddleware(first, second)`; java: `.addInterceptor(first).addInterceptor(second)`; php: `'middleware' => [$first, $second]`; rust: `.middleware(first).middleware(second)`).
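
One way to picture the next handler is to build the chain from the end of the list: the last middleware receives the function that sends the request, and every earlier middleware receives the middleware after it. This is a sketch of the idea, not the SDK’s implementation, and `build_chain`, `first`, `second`, and `send` are hypothetical names.

```python
from functools import partial


def build_chain(middleware, send):
    # Hypothetical helper. Start from the function that sends the request,
    # then wrap it with each middleware, from last to first.
    handler = send
    for mw in reversed(middleware):
        handler = partial(mw, call_next=handler)
    return handler


def first(request, call_next):
    # The next handler here is `second`.
    return call_next(request + ["first"])


def second(request, call_next):
    # The next handler here is `send`.
    return call_next(request + ["second"])


def send(request):
    # Hypothetical HTTP client that reports the path the request took.
    return " > ".join(request + ["http"])


chain = build_chain([first, second], send)
route = chain([])
print(route)  # first > second > http
```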

### Adding middleware for one request

You can add middleware to one request without changing the client. In this example, the client has a logging middleware. One request also runs a timing middleware, and other requests run only the logging middleware. The snippets assume that you have already defined both middleware.

<CodeGroup exclude="shell">
  <CodeGroupItem language="cURL">
    Middleware is a feature of the [Anthropic SDK](https://platform.claude.com/docs/en/cli-sdks-libraries/overview). Raw HTTP requests have no equivalent.
  </CodeGroupItem>

  <CodeGroupItem language="CLI">
    Middleware is a feature of the [Anthropic SDK](https://platform.claude.com/docs/en/cli-sdks-libraries/overview). The CLI has no equivalent.
  </CodeGroupItem>

  ```python Python
  from anthropic import Anthropic

  client = Anthropic(middleware=[logging_middleware])

  # with_middleware() returns a copy of the client. To add more than one middleware,
  # pass each as its own argument: with_middleware(first, second).
  # In the copy, the client's middleware comes first, and the added middleware comes last.
  # The copy shares the client's HTTP client, so don't close the copy.
  message = client.with_middleware(timing_middleware).messages.create(
      model="claude-opus-5-6",
      max_tokens=1024,
      messages=[{"role": "user", "content": "Hello, Claude"}],
  )
  ```

  ```typescript TypeScript
  import Anthropic from "@anthropic-ai/sdk";

  const client = new Anthropic({ middleware: [loggingMiddleware] });

  // For this request, the SDK adds timingMiddleware to the end of the client's
  // middleware list. The SDK doesn't replace the client's middleware.
  const message = await client.messages.create(
    {
      model: "claude-opus-5-6",
      max_tokens: 1024,
      messages: [{ role: "user", content: "Hello, Claude" }]
    },
    { middleware: [timingMiddleware] }
  );
  ```

  <CodeGroupItem>
    To add a handler for one request in C#, set a new list of handlers on a copy of the client. `WithOptions()` returns the copy, and setting `Handlers` in the `WithOptions()` call replaces the whole list. The handlers run in the order of the new list.

    ```csharp C#
    AnthropicClient client = new() { Handlers = [CreateLoggingHandler()] };

    var message = await client
        .WithOptions(options =>
            options with { Handlers = [CreateLoggingHandler(), CreateTimingHandler()] }
        )
        .Messages.Create(new MessageCreateParams
        {
            Model = Model.ClaudeOpus5_6,
            MaxTokens = 1024,
            Messages = [new UserMessageParam { Content = "Hello, Claude" }],
        });
    ```

    Create a new instance of each handler. Don’t reuse the client’s handler instances (for example, `[.. options.Handlers, extra]`). Reusing an instance causes an exception immediately or on a later request.

    The copy shares the client’s `HttpClient`, so don’t call `Dispose()` on the copy.
  </CodeGroupItem>

  <CodeGroupItem>
    ```go Go
    client := anthropic.NewClient(option.WithMiddleware(loggingMiddleware))

    // For this request, the SDK adds timingMiddleware to the end of the client's
    // middleware list. The SDK doesn't replace the client's middleware.
    message, err := client.Messages.New(context.TODO(), anthropic.MessageNewParams{
    	Model:     anthropic.ModelClaudeOpus5_6,
    	MaxTokens: 1024,
    	Messages: []anthropic.MessageParam{
    		anthropic.NewUserMessage(anthropic.NewTextBlock("Hello, Claude")),
    	},
    }, option.WithMiddleware(timingMiddleware))
    if err != nil {
    	panic(err)
    }
    fmt.Printf("%+v\n", message.Content)
    ```

    If you use the Go SDK’s `bedrock`, `vertex`, or `aws` package, the SDK prepares the request for that package’s platform before the added middleware runs. The added middleware sees the prepared request, which can differ from the original request. The `bedrock` and `vertex` packages can change the request’s URL and body. The `aws` package doesn’t change the URL or body. Code examples in this documentation import the `aws` package as `anthropicaws`, and the following paragraphs use that name.

    The `bedrock` and `anthropicaws` packages also sign the request with AWS Signature Version 4. Each package computes the signature from the request, so don’t change a signed request. These packages don’t sign the request if you authenticate with an API key.

    To change the request, register the middleware on the client. If you pass an option from the `bedrock` or `vertex` package to `anthropic.NewClient()`, put `option.WithMiddleware()` before that option. `bedrock.NewMantleClient()` and `anthropicaws.NewClient()` accept `option.WithMiddleware()` in any position.

    The [refusal-fallback middleware](https://platform.claude.com/docs/en/cli-sdks-libraries/middleware#built-in-middleware) needs the original request, so register it on the client in the same way.
  </CodeGroupItem>

  ```java Java
  AnthropicClient client = AnthropicOkHttpClient.builder()
      .fromEnv()
      .addInterceptor(loggingInterceptor)
      .build();

  MessageCreateParams params = MessageCreateParams.builder()
      .model(Model.CLAUDE_OPUS_5_6)
      .maxTokens(1024)
      .addUserMessage("Hello, Claude")
      .build();

  // withOptions() returns a copy of the client with the client's interceptors.
  // The copy shares the client's HTTP client, so don't close the copy.
  // addInterceptor() puts timingInterceptor last in the copy's interceptor list.
  Message message = client
      .withOptions(options -> options.addInterceptor(timingInterceptor))
      .messages()
      .create(params);
  ```

  ```php PHP
  $client = new Client(requestOptions: ['middleware' => [$loggingMiddleware]]);

  // For this request, the SDK adds $timingMiddleware to the end of the client's
  // middleware list. The SDK doesn't replace the client's middleware.
  $message = $client->messages->create(
      maxTokens: 1024,
      messages: [['role' => 'user', 'content' => 'Hello, Claude']],
      model: Model::CLAUDE_OPUS_5_6,
      requestOptions: ['middleware' => [$timingMiddleware]],
  );
  ```

  ```ruby Ruby
  require "anthropic"

  client = Anthropic::Client.new(middleware: [logging_middleware])

  # For this request, the SDK adds timing_middleware to the end of the client's
  # middleware list. The SDK doesn't replace the client's middleware.
  message = client.messages.create(
    model: Anthropic::Model::CLAUDE_OPUS_5_6,
    max_tokens: 1024,
    messages: [{ role: "user", content: "Hello, Claude" }],
    request_options: { middleware: [timing_middleware] }
  )
  ```

  ```rust Rust
  let client = ClientBuilder::from_env().middleware(logging).build()?;

  let question = MessageParam::user("Hello, Claude");
  let params = MessageCreateParams::builder()
      .model(Model::ClaudeOpus5_6)
      .max_tokens(1024)
      .messages([question])
      .build();

  // For this request, the SDK adds `timing` to the end of the client's middleware
  // list. The SDK doesn't replace the client's middleware.
  let message = client.messages().create(params).middleware(timing).await?;
  ```
</CodeGroup>
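
The examples above use a timing middleware without defining it. A minimal Python sketch could look like the following. It uses the same `(request, call_next)` parameters and the same `request.method` and `request.url` attributes as the logging example. The `durations` list, `fake_request`, and `fake_call_next` are hypothetical.

```python
import time
from types import SimpleNamespace

durations: list[float] = []


def timing_middleware(request, call_next):
    start = time.perf_counter()

    # Forward the request to the next handler
    response = call_next(request)

    elapsed = time.perf_counter() - start
    durations.append(elapsed)
    print(f"{request.method} {request.url} took {elapsed * 1000:.1f} ms")

    return response


# Hypothetical stand-ins that let the sketch run without the SDK.
fake_request = SimpleNamespace(method="POST", url="https://example.invalid/messages")


def fake_call_next(request):
    time.sleep(0.01)  # Simulates network latency
    return SimpleNamespace(status_code=200)


response = timing_middleware(fake_request, fake_call_next)
```

Because middleware runs once for each attempt, each recorded duration covers one attempt, not the whole call.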

## Middleware ordering

Middleware runs in the order in which you register it, and each middleware wraps the next middleware. The first middleware’s “before” code runs first, and that middleware’s “after” code runs last.

For example, register a logging middleware first and a timing middleware second. The logging middleware wraps the timing middleware, and the code runs in this order:

1. The logging middleware’s “before” code.
2. The timing middleware’s “before” code.
3. The timing middleware’s “after” code.
4. The logging middleware’s “after” code.
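
The steps above can be traced with a small sketch that nests the two middleware by hand. It doesn’t use the SDK, and `make_middleware`, `send`, and `events` are hypothetical names. The HTTP client sends the request between steps 2 and 3.

```python
events: list[str] = []


def make_middleware(name):
    # Hypothetical factory for a middleware that records when its code runs.
    def middleware(request, call_next):
        events.append(f"{name} before")
        response = call_next(request)
        events.append(f"{name} after")
        return response

    return middleware


def send(request):
    # Hypothetical HTTP client.
    events.append("send")
    return "response"


logging_mw = make_middleware("logging")
timing_mw = make_middleware("timing")

# logging_mw is registered first, so it wraps timing_mw.
logging_mw("request", lambda request: timing_mw(request, send))
print(events)
# ['logging before', 'timing before', 'send', 'timing after', 'logging after']
```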

When you add middleware for one request, every SDK except the C# SDK puts the added middleware after the client’s middleware. As a result, the client’s middleware wraps the added middleware. In the C# SDK, you set a whole new list of handlers for that request. The handlers run in the order of that list. In the example under [Adding middleware for one request](https://platform.claude.com/docs/en/cli-sdks-libraries/middleware#adding-middleware-for-one-request), the logging middleware wraps the timing middleware. The code runs in the order of steps 1 to 4.
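
The difference between the two behaviors can be sketched with plain lists of names. The `trace` helper is hypothetical and only models the wrapping order. It shows that when the new list replaces the client’s list, as in the C# SDK, a handler that you leave out of the new list doesn’t run.

```python
def trace(names: list[str]) -> list[str]:
    # Hypothetical helper: each entry wraps everything after it in the list.
    if not names:
        return []
    head, *rest = names
    return [f"{head} before", *trace(rest), f"{head} after"]


client_middleware = ["logging"]

# Append behavior: the added middleware goes after the client's middleware.
appended = trace(client_middleware + ["timing"])
print(appended)
# ['logging before', 'timing before', 'timing after', 'logging after']

# Replace behavior: only the entries in the new list run.
replaced = trace(["timing"])
print(replaced)  # ['timing before', 'timing after']
```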

## Replacing the HTTP client

Unless you use the Ruby SDK, you can replace the HTTP client by setting `http_client` (typescript: `fetch`; csharp: `HttpClient`; go: `option.WithHTTPClient()`; java: `ClientOptions.builder().httpClient()`; php: `requestOptions: ['transporter' => $httpClient]`) when you create the client. In the Ruby SDK, `Anthropic::Client.new` takes a `proxy` option.

The [Python SDK](https://platform.claude.com/docs/en/cli-sdks-libraries/sdks/python#configuring-the-http-client), [TypeScript SDK](https://platform.claude.com/docs/en/cli-sdks-libraries/sdks/typescript#customizing-the-fetch-client), and [Java SDK](https://platform.claude.com/docs/en/cli-sdks-libraries/sdks/java#http-client-customization) pages give the details for those SDKs.

A custom HTTP client doesn’t bypass middleware. A request reaches the HTTP client after all middleware has run its “before” code.
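
The following sketch models this arrangement: the HTTP client is the innermost handler, so it receives the request as the middleware left it. `ToyClient`, `RecordingHTTPClient`, `add_tag`, and the `x-tag` header are hypothetical and don’t match the interface that any SDK expects from a custom HTTP client.

```python
from functools import partial


class RecordingHTTPClient:
    """Hypothetical custom HTTP client that records each request it receives."""

    def __init__(self):
        self.received = []

    def send(self, request):
        self.received.append(request)
        return 200


class ToyClient:
    """Hypothetical client that places the HTTP client at the end of the chain."""

    def __init__(self, http_client, middleware):
        handler = http_client.send
        for mw in reversed(middleware):
            handler = partial(mw, call_next=handler)
        self._handler = handler

    def request(self, request):
        return self._handler(request)


def add_tag(request, call_next):
    # "Before" code: forward a copy with one extra (hypothetical) header.
    headers = {**request["headers"], "x-tag": "demo"}
    return call_next({**request, "headers": headers})


http = RecordingHTTPClient()
status = ToyClient(http, [add_tag]).request({"path": "/example", "headers": {}})
print(http.received)  # [{'path': '/example', 'headers': {'x-tag': 'demo'}}]
```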

## Built-in middleware

The SDK includes a refusal-fallback middleware, which runs only if you register it. When Claude declines a request (`stop_reason: "refusal"`) that you sent through `client.beta.messages` (csharp, go: `client.Beta.Messages`; java: `client.beta().messages()`; php: `$client->beta->messages`), this middleware automatically sends the request again to a fallback model. That second request passes through only the middleware registered after the refusal-fallback middleware.

On a streaming request, the refusal-fallback middleware can return a refusal to your code without sending the request again, even when a fallback model remains.
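
The following sketch shows why registration order matters for the second request. `toy_fallback` is a simplified, hypothetical stand-in for the built-in middleware, not its implementation, and it models only non-streaming requests. The model names and the other helpers are also hypothetical.

```python
from functools import partial

log: list[str] = []


def logger(name):
    # Hypothetical middleware that records the model of each request it sees.
    def middleware(request, call_next):
        log.append(f"{name}:{request['model']}")
        return call_next(request)

    return middleware


def toy_fallback(request, call_next):
    # Simplified stand-in, not the SDK's refusal-fallback middleware.
    response = call_next(request)
    if response["stop_reason"] == "refusal":
        # The second call reaches only the handlers after this middleware.
        response = call_next({**request, "model": "fallback-model"})
    return response


def send(request):
    # Hypothetical HTTP client: the primary model always declines.
    refused = request["model"] == "primary-model"
    return {"model": request["model"], "stop_reason": "refusal" if refused else "end_turn"}


handler = send
for mw in reversed([logger("outer"), toy_fallback, logger("inner")]):
    handler = partial(mw, call_next=handler)

result = handler({"model": "primary-model"})
print(log)  # ['outer:primary-model', 'inner:primary-model', 'inner:fallback-model']
```

In this model, a logging middleware sees the fallback request only if you register it after the fallback middleware.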

[Refusals and fallback](https://platform.claude.com/docs/en/build-with-claude/refusals-and-fallback) lists the models whose safety classifiers can decline requests. [Client-side fallback](https://platform.claude.com/docs/en/build-with-claude/refusals-and-fallback/client-side-fallback) covers setup and gives examples for each language.

## Availability

SDK middleware is available or in beta, depending on the API.

### API support

* **[Managed Agents](https://platform.claude.com/docs/en/managed-agents/overview)**: Middleware runs on your SDK client’s calls to the Managed Agents API. It doesn’t see the model calls that the agent makes inside its loop.

#### Claude API, [Claude Platform on AWS](https://platform.claude.com/docs/en/build-with-claude/claude-platform-on-aws), [Claude Models on Google Cloud (Anthropic managed)](https://platform.claude.com/docs/en/build-with-claude/claude-models-on-google-cloud/anthropic-managed)

| API | Status | Models |
| ----- | ----- | ----- |
| [Messages API](https://platform.claude.com/docs/en/build-with-claude/working-with-messages) | Available | [All models](https://platform.claude.com/docs/en/models/overview) |
| [Managed Agents](https://platform.claude.com/docs/en/managed-agents/overview) | Beta | All models |

#### [Amazon Bedrock](https://platform.claude.com/docs/en/build-with-claude/claude-in-amazon-bedrock), [Amazon Bedrock (bedrock-runtime)](https://platform.claude.com/docs/en/build-with-claude/claude-on-amazon-bedrock-legacy), [Claude Models on Google Cloud (Google managed)](https://platform.claude.com/docs/en/build-with-claude/claude-models-on-google-cloud/google-managed), [Microsoft Foundry](https://platform.claude.com/docs/en/build-with-claude/claude-in-microsoft-foundry)

| API | Status | Models |
| ----- | ----- | ----- |
| [Messages API](https://platform.claude.com/docs/en/build-with-claude/working-with-messages) | Available | All models |